---
name: session-report
description: Generate an explorable HTML report of Claude Code session usage (tokens, cache, subagents, skills, expensive prompts) from ~/.claude/projects transcripts.
---

# Session Report

Produce a self-contained HTML report of Claude Code usage and save it to the current working directory.

## Steps

1. **Get data.** Run the bundled analyzer. The default window is the last 7 days; honor a different range if the user passed one (e.g. `24h`, `30d`, or `all`). The script `analyze-sessions.mjs` lives in the same directory as this SKILL.md (`<skill-dir>` below); use its absolute path:
   ```sh
   node <skill-dir>/analyze-sessions.mjs --json --since 7d > /tmp/session-report.json
   ```
   For `all` (all-time), omit `--since`.

2. **Read** `/tmp/session-report.json`. Skim `overall`, `by_project`, `by_subagent_type`, `by_skill`, `cache_breaks`, `top_prompts`.

3. **Copy the template** (also bundled alongside this SKILL.md) to the output path in the current working directory:
   ```sh
   cp <skill-dir>/template.html ./session-report-$(date +%Y%m%d-%H%M).html
   ```

4. **Edit the output file** (use Edit, not Write, so the template's JS/CSS is preserved):
   - Replace the contents of `<script id="report-data" type="application/json">` with the full JSON from step 1. The page's JS renders the hero total, all tables, bars, and drill-downs from this blob automatically.
   - Fill the `<!-- AGENT: anomalies -->` block with **3–5 one-line findings**. Express figures as a **% of total tokens** wherever possible (total = `overall.input_tokens.total + overall.output_tokens`). Use this exact markup for each finding:
     ```html
     <div class="take bad"><div class="fig">41.2%</div><div class="txt"><b>cc-monitor</b> consumed 41% of the week across just 3 sessions</div></div>
     ```
     Classes: `take bad` for waste/anomalies (red), `take good` for healthy signals (green), `take info` for neutral facts (blue). The `.fig` is one short number (a %, a count, or a multiplier like `12×`). The `.txt` is one plain-English sentence naming the project/skill/prompt; wrap the subject in `<b>`. Look for: a project or skill consuming a disproportionate share, a cache-hit rate <85%, a single prompt >2% of total, subagent types averaging >1M tokens/call, or clustered cache breaks.
   - Fill the `<!-- AGENT: optimizations -->` block (at the **bottom** of the page) with 1–4 `<div class="callout">` suggestions, each tied to a specific row (e.g. "`/weekly-status` spawned 7 subagents for 8.1% of total; scope it to fewer parallel agents").
   - Do not restructure existing sections.

5. **Report** the saved file path to the user. Do not open it or render it.
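
The percentage, threshold, and markup rules in step 4 can be sketched as follows. This is a minimal sketch, not part of the analyzer or the template: the helper names (`totalTokens`, `share`, `flags`, `escapeHtml`, `takeLine`), their parameters, and the sample numbers are hypothetical. Only `overall.input_tokens.total` and `overall.output_tokens` are field names from step 4, so the threshold check takes plain numbers rather than assuming a row schema.

```javascript
// All helpers here are hypothetical; they are not exported by the analyzer.

// Denominator from step 4: total input tokens plus output tokens.
function totalTokens(report) {
  return report.overall.input_tokens.total + report.overall.output_tokens;
}

// Format a token count as a one-decimal share of the total.
function share(tokens, report) {
  return ((tokens / totalTokens(report)) * 100).toFixed(1) + "%";
}

// The three numeric thresholds from step 4. Assumption: the rate and share
// are fractions in [0, 1]; the parameter names are illustrative.
function flags({ cacheHitRate, promptShare, tokensPerCall }) {
  const found = [];
  if (cacheHitRate < 0.85) found.push("cache-hit");
  if (promptShare > 0.02) found.push("prompt");
  if (tokensPerCall > 1000000) found.push("subagent");
  return found;
}

// Project names and prompt text may contain markup characters.
function escapeHtml(text) {
  return text.replace(/&/g, "&amp;").replace(/</g, "&lt;").replace(/>/g, "&gt;");
}

// Build one finding; `kind` is "bad", "good", or "info".
function takeLine(kind, fig, subject, rest) {
  return (
    `<div class="take ${kind}"><div class="fig">${escapeHtml(fig)}</div>` +
    `<div class="txt"><b>${escapeHtml(subject)}</b> ${escapeHtml(rest)}</div></div>`
  );
}

// Made-up numbers for illustration only.
const sample = { overall: { input_tokens: { total: 900000 }, output_tokens: 100000 } };
const finding = takeLine(
  "bad",
  share(412000, sample),
  "cc-monitor",
  "consumed 41% of the week across just 3 sessions"
);
console.log(finding);
```

Escaping matters because a quoted prompt can contain `<` or `&`, which the browser would otherwise parse as markup inside `.txt`.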

## Notes

- The template is the source of interactivity (sorting, expand/collapse, block-char bars). Your job is data + narrative, not markup.
- Keep commentary terse and specific: reference actual project names, numbers, and timestamps from the JSON.
- `top_prompts` already includes subagent tokens and rolls task-notification continuations into the originating prompt.
- If the JSON is >2MB, trim `top_prompts` and `cache_breaks` to 100 entries each before embedding (they should already be capped).
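
The size check can be sketched together with one precaution for embedding. This is a minimal sketch. The `prepareBlob` helper, its constants, and the `text` field in the sample are hypothetical.

```javascript
// The 2MB and 100-entry limits from the note above.
const MAX_BYTES = 2 * 1024 * 1024;
const MAX_ENTRIES = 100;

// Hypothetical helper: returns the string to paste into the report-data tag.
function prepareBlob(report) {
  let data = report;
  const bytes = new TextEncoder().encode(JSON.stringify(report)).length;
  if (bytes > MAX_BYTES) {
    data = {
      ...report,
      top_prompts: report.top_prompts.slice(0, MAX_ENTRIES),
      cache_breaks: report.cache_breaks.slice(0, MAX_ENTRIES),
    };
  }
  // In JSON, "<" can only occur inside strings, so the \u003c escape is
  // lossless and keeps "</script>" in a prompt from closing the tag early.
  return JSON.stringify(data).replace(/</g, "\\u003c");
}

// Made-up input; `text` is an illustrative field name.
const blob = prepareBlob({
  top_prompts: [{ text: "why does </script> break my page?" }],
  cache_breaks: [],
});
console.log(blob);
```

An HTML parser ends a `<script>` element at the first literal `</script>`, even when `type="application/json"`, so a transcript that quotes that tag would otherwise truncate the data.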
